# Hooks

Claude Code hook examples, one folder per hook. Each folder contains the hook's script(s), the `settings.json` snippet that registers the hook, and a README based on [`_template/README.md`](../../_template/README.md) explaining what the hook does, why we wrote it and what to watch out for.
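
To give a rough idea of what such a `settings.json` snippet looks like, here is a minimal sketch that registers one script to run before Bash tool calls. The script name `hypothetical-hook.sh` and its location under `.claude/hooks/` are placeholders, not files in this repo. The `PreToolUse` event and `Bash` matcher are just one possible choice, and each hook's own folder has the snippet to actually use.

```json
{
  "hooks": {
    "PreToolUse": [
      {
        "matcher": "Bash",
        "hooks": [
          {
            "type": "command",
            "command": "\"$CLAUDE_PROJECT_DIR\"/.claude/hooks/hypothetical-hook.sh"
          }
        ]
      }
    ]
  }
}
```

Building the path from `$CLAUDE_PROJECT_DIR` keeps it independent of the current working directory, and the escaped quotes keep it working when the project path contains spaces. Because the script is invoked directly here, it needs to be executable (`chmod +x`).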

Coming soon:

- A hook setup that reads your `CLAUDE.md` and points out rules that would be more reliable as hooks.

See the [Claude Code hooks documentation](https://docs.claude.com/en/docs/claude-code/hooks) for how hooks work.
